# anthropic-java-detekt-rules

Custom detekt rules for the Java SDK house style: the "Kotlin source, Java callers" interop conventions that built-in detekt rules can't express.

## Iterating on a rule

```bash
./gradlew :anthropic-java-detekt-rules:test   # unit tests
./scripts/detekt-baseline                     # regenerate config/detekt/baseline-*.xml
./scripts/lint                                # ktfmt + detekt
```

After editing rule code, run `./scripts/detekt-baseline` so the baselines record the violations the updated rule now reports.
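
To see how an edit changed a rule's reach, it can help to count baseline entries per rule before and after regenerating. A minimal sketch, assuming the files use detekt's usual baseline layout of one `<ID>RuleId:signature</ID>` entry per line; `baseline_counts` is a hypothetical helper, not one of the repo's scripts:

```bash
# Hypothetical helper: print "<count> <RuleId>" for the given baseline files.
# Assumes one <ID>RuleId:signature</ID> entry per line.
baseline_counts() {
  # Keep the text between <ID> and the first colon, then tally, largest first.
  sed -n 's|.*<ID>\([^:]*\):.*|\1|p' "$@" | sort | uniq -c | sort -rn
}
```

Run `baseline_counts config/detekt/baseline-*.xml` on either side of `./scripts/detekt-baseline`. A sudden jump for one rule may mean it matches more than intended.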

## Adding a rule

1. `src/main/kotlin/com/anthropic/detekt/YourRule.kt`: write the rule class
2. `AnthropicRuleSetProvider.kt`: register the rule, in alphabetical order
3. `src/main/resources/config/config.yml`: add a default `active: true` entry, in alphabetical order
4. `config/detekt/detekt.yml`: enable the rule under `anthropic:`, with any `excludes`
5. `AnthropicRulesTest.kt`: add a test (use `compileAndLintWithContext(env, ...)` if the rule is annotated with `@RequiresTypeResolution`)

Then run `./scripts/detekt-baseline` and commit the updated baselines.
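
Step 1 could be scaffolded as follows, which also shows the rough shape of a rule class. This is a sketch, assuming the detekt 1.x API (`io.gitlab.arturbosch.detekt.api`), a `com.anthropic.detekt` package inferred from the path, and a shell at the repo root. The `new_rule` helper is hypothetical, and the `@JvmOverloads` check is only a placeholder, not necessarily a rule this module enforces:

```bash
# Hypothetical helper: write a skeleton rule class. Run from the repo root.
new_rule() {
  local rule="$1"
  local dir="anthropic-java-detekt-rules/src/main/kotlin/com/anthropic/detekt"
  local file="$dir/$rule.kt"

  # Refuse to overwrite an existing rule.
  if [ -e "$file" ]; then
    echo "$file already exists" >&2
    return 1
  fi

  mkdir -p "$dir"
  # Unquoted heredoc, so $rule expands into the class name.
  cat > "$file" <<EOF
package com.anthropic.detekt

// Assumption: detekt 1.x API.
import io.gitlab.arturbosch.detekt.api.CodeSmell
import io.gitlab.arturbosch.detekt.api.Config
import io.gitlab.arturbosch.detekt.api.Debt
import io.gitlab.arturbosch.detekt.api.Entity
import io.gitlab.arturbosch.detekt.api.Issue
import io.gitlab.arturbosch.detekt.api.Rule
import io.gitlab.arturbosch.detekt.api.Severity
import org.jetbrains.kotlin.psi.KtNamedFunction

class $rule(config: Config = Config.empty) : Rule(config) {
    override val issue =
        Issue(javaClass.simpleName, Severity.Style, "TODO: describe the rule.", Debt.FIVE_MINS)

    override fun visitNamedFunction(function: KtNamedFunction) {
        super.visitNamedFunction(function)

        // Placeholder check (replace it): default arguments without @JvmOverloads.
        val hasDefaults = function.valueParameters.any { it.hasDefaultValue() }
        val hasOverloads =
            function.annotationEntries.any { it.shortName?.asString() == "JvmOverloads" }
        if (hasDefaults && !hasOverloads) {
            report(CodeSmell(issue, Entity.from(function), "Java callers must pass every argument."))
        }
    }
}
EOF
  echo "$file"
}
```

`new_rule YourRule` prints the path it created; steps 2 to 5 stay manual. The placeholder inspects syntax only, so it should not need `@RequiresTypeResolution`.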

## Suppressing a finding

- `@Suppress("RuleId")` at the declaration: for permanent, intentional exemptions (e.g. a reflection contract). This keeps the exemption, and a comment giving its reason, next to the code.
- Baseline (`config/detekt/baseline-*.xml`): for pre-existing violations to fix later. Regenerate it with `./scripts/detekt-baseline`; don't edit it by hand.
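
Because a finding can be silenced in either place, auditing a rule means checking both. A rough sketch, assuming a shell at the repo root, single-line `Suppress` annotations, and `<ID>RuleId:signature</ID>` baseline entries; `list_exemptions` is a hypothetical helper:

```bash
# Hypothetical helper: list where a rule is silenced. Run from the repo root.
list_exemptions() {
  local rule="$1"

  echo "== Suppress annotations =="
  # Matches @Suppress("RuleId") and @file:Suppress("RuleId") on a single line.
  grep -rn --include='*.kt' "Suppress(.*\"${rule}\"" . || true

  echo "== Baseline entries =="
  # Assumes entries look like <ID>RuleId:signature</ID>.
  grep -HF "<ID>${rule}:" config/detekt/baseline-*.xml || true
}
```

This is a plain text search, so it misses annotations split across lines and any suppression that doesn't spell the bare rule ID. A baseline entry that turns out to be intentional is probably better moved to an `@Suppress`.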
